# Road trip planner has moved

This example now lives in the Claude Quickstarts repo:

**[claude-quickstarts/managed-agents/roadtrip-planner](https://github.com/anthropics/claude-quickstarts/tree/main/managed-agents/roadtrip-planner)**

It is a runnable app rather than a notebook, and runnable apps belong in [claude-quickstarts](https://github.com/anthropics/claude-quickstarts). This repo keeps the notebook demos, including [`CMA_coordinate_specialist_team.ipynb`](../CMA_coordinate_specialist_team.ipynb) and [`CMA_watch_subagents_live.ipynb`](../CMA_watch_subagents_live.ipynb), which cover the same `multiagent` and `event_deltas` features in notebook form.

## If you set up the old version

The moved app demonstrates the same four features as the old version. Three things changed in the move:

- The two agents, the environment, and the vault are now defined in YAML under `agents/` and created by `./agents/setup.sh` together with the [`ant` CLI](https://platform.claude.com/docs/en/cli-sdks-libraries/cli/quickstart). `npm run setup` and `npm run teardown` are gone; to tear down, run `./agents/teardown.sh`.
- Configuration is read from `.env` instead of `.env.local`, and the resource ID variables use the `CLAUDE_*` prefix (`CLAUDE_VAULT_ID`, `CLAUDE_AGENT_ID`) instead of `ROADTRIP_PLANNER_*`.
- The directory is `roadtrip-planner` (hyphen), not `roadtrip_planner` (underscore).

The last version of the code that lived here is at [`a97b9a2`](https://github.com/anthropics/claude-cookbooks/tree/a97b9a2dc300635f0c26b5e05d0b54bbe0279ee5/managed_agents/roadtrip_planner).
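
To get that version locally, one option is to clone this repo and check out the commit. The sketch below uses the commit hash from the link above; the function name `fetch_old_version` and the default directory name are hypothetical, and the clone URL is inferred from the link.

```shell
# Hypothetical helper: clone the repo and check out the last commit with the old code.
# Assumption: the clone URL is inferred from the GitHub link to the commit.
fetch_old_version() {
  dest="${1:-claude-cookbooks-a97b9a2}"  # hypothetical default directory name
  git clone https://github.com/anthropics/claude-cookbooks.git "$dest" &&
    git -C "$dest" checkout --detach a97b9a2dc300635f0c26b5e05d0b54bbe0279ee5
}
```

After `fetch_old_version` finishes, the old code is under `managed_agents/roadtrip_planner` inside the clone.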
